Claude Platform
Build frontier agents on the Claude Platform
Frontier models, harnesses, context management, and infrastructure designed to work together.
Save 50% with batch processing.
Fable 5.1
Next-generation intelligence for long-running agents
- Multi-day autonomous projects
- Expert-level work for frontier research
- Prompt caching, read: $0.25 / MTok
- Prompt caching, write: $12.50 / MTok
- Input: $10 / MTok
- Output: $50 / MTok
Opus 5.5
Daily driver for agentic coding and enterprise work
- Long-horizon coding and large migrations
- Multi-step agents across enterprise tools and data
- Prompt caching, read: $0.20 / MTok
- Prompt caching, write: $5 / MTok
- Input: $4 / MTok
- Output: $20 / MTok
Sonnet 5.5
High-performance model for coding and agents
- Everyday coding and developer loops
- Customer-facing agents and multi-tool workflows at scale
- Prompt caching, read: $0.10 / MTok
- Prompt caching, write: $2.50 / MTok
- Input: $2 / MTok
- Output: $10 / MTok
Haiku 5.5
Fastest, most cost-effective model
- Real-time, latency-sensitive product experiences
- Sub-agents inside larger multi-model systems
- Prompt caching, read: $0.01 / MTok (prompts ≤ 100K tokens), $0.05 / MTok (prompts > 100K tokens)
- Prompt caching, write: $0.125 / MTok (prompts ≤ 100K tokens), $0.625 / MTok (prompts > 100K tokens)
- Input: $0.10 / MTok (prompts ≤ 100K tokens), $0.50 / MTok (prompts > 100K tokens)
- Output: $0.50 / MTok (prompts ≤ 100K tokens), $2.50 / MTok (prompts > 100K tokens)
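Haiku 5.5 is the one model here with two price tiers. The following is a minimal sketch of the arithmetic, assuming MTok means one million tokens, 100K means exactly 100,000 tokens, and the prompt size selects a single tier for the whole request. The function name `haiku_cost` is hypothetical.

```python
# Haiku 5.5 rates in USD per million tokens (MTok).
TIER_LIMIT = 100_000  # assumption: "100K" is exactly 100,000 tokens
SMALL_PROMPT = {"input": 0.10, "output": 0.50}
LARGE_PROMPT = {"input": 0.50, "output": 2.50}


def haiku_cost(prompt_tokens: int, output_tokens: int) -> float:
    """Hypothetical helper: estimated USD cost of one uncached request."""
    # Assumption: one tier applies to every token in the request.
    rates = SMALL_PROMPT if prompt_tokens <= TIER_LIMIT else LARGE_PROMPT
    total = prompt_tokens * rates["input"] + output_tokens * rates["output"]
    return total / 1_000_000


print(f"{haiku_cost(100_000, 2_000):.4f}")  # 0.0110
print(f"{haiku_cost(150_000, 2_000):.4f}")  # 0.0800
```

Under these assumptions, a prompt that crosses the 100K line pays five times the rate on both input and output.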
For workloads that need to run in the US, US-only inference is available at 1.1x pricing for input and output tokens.
Run Opus 5.5 up to 2.5x faster with fast mode, at 2x standard pricing.
Prompt caching prices reflect a 5-minute TTL (time to live); extended prompt caching is covered separately.
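The US-only and fast mode multipliers can be folded into a rough per-request estimate. This sketch uses the listed input and output prices and ignores caching. The helper `request_cost` is hypothetical, and it applies one modifier at a time.

```python
# (input, output) prices in USD per million tokens.
PRICES = {
    "Fable 5.1": (10.0, 50.0),
    "Opus 5.5": (4.0, 20.0),
    "Sonnet 5.5": (2.0, 10.0),
}


def request_cost(model, input_tokens, output_tokens, us_only=False, fast=False):
    """Hypothetical helper: estimated USD cost of one uncached request."""
    if fast and model != "Opus 5.5":
        raise ValueError("fast mode is only listed for Opus 5.5")
    if us_only and fast:
        raise ValueError("this helper estimates one modifier at a time")
    input_price, output_price = PRICES[model]
    cost = (input_tokens * input_price + output_tokens * output_price) / 1_000_000
    if us_only:
        cost *= 1.1  # US-only inference multiplier
    if fast:
        cost *= 2.0  # fast mode multiplier
    return cost


print(f"{request_cost('Opus 5.5', 50_000, 5_000):.2f}")                # 0.30
print(f"{request_cost('Opus 5.5', 50_000, 5_000, us_only=True):.2f}")  # 0.33
print(f"{request_cost('Opus 5.5', 50_000, 5_000, fast=True):.2f}")     # 0.60
```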
Access Claude’s frontier models through the Messages API to build with full control and customization.
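To show the general shape of a Messages API call, this minimal sketch builds a request without sending it. The endpoint URL, header names, version string, and body fields follow the API reference. `MODEL_ID` is a placeholder and `build_request` is a hypothetical helper.

```python
import json
import os
import urllib.request


def build_request(prompt: str, model: str = "MODEL_ID") -> urllib.request.Request:
    """Hypothetical helper: assemble a single-turn request (not sent here)."""
    body = {
        "model": model,  # placeholder: substitute a real model identifier
        "max_tokens": 1024,
        "messages": [{"role": "user", "content": prompt}],
    }
    return urllib.request.Request(
        "https://api.anthropic.com/v1/messages",
        data=json.dumps(body).encode("utf-8"),
        headers={
            "x-api-key": os.environ.get("ANTHROPIC_API_KEY", ""),
            "anthropic-version": "2026-10-21",
            "content-type": "application/json",
        },
        method="POST",
    )


request = build_request("Summarize this ticket in one sentence.")
print(request.get_method(), request.full_url)
```

Passing the object to `urllib.request.urlopen` would send it once a valid key and model identifier are in place.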
Code execution
Run Python code, create visualizations, and analyze data in API calls.
Structured outputs
Ensure Claude's responses conform to your JSON schema.
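As a small illustration of what conforming to a schema means, this sketch defines a hypothetical ticket schema and a hand-written checker. The checker covers only the keywords used here; it is not a full JSON Schema validator and is not how the platform enforces the schema.

```python
import json

# Hypothetical schema for a ticket classification response.
TICKET_SCHEMA = {
    "type": "object",
    "properties": {
        "category": {"type": "string", "enum": ["billing", "bug", "other"]},
        "urgent": {"type": "boolean"},
    },
    "required": ["category", "urgent"],
    "additionalProperties": False,
}
PY_TYPES = {"string": str, "boolean": bool}


def conforms(text: str, schema: dict) -> bool:
    """Hypothetical checker for flat objects with no extra properties."""
    try:
        data = json.loads(text)
    except json.JSONDecodeError:
        return False
    if not isinstance(data, dict) or any(k not in data for k in schema["required"]):
        return False
    for key, value in data.items():
        spec = schema["properties"].get(key)
        if spec is None:  # unknown keys are always rejected
            return False
        if not isinstance(value, PY_TYPES[spec["type"]]):
            return False
        if "enum" in spec and value not in spec["enum"]:
            return False
    return True


print(conforms('{"category": "bug", "urgent": true}', TICKET_SCHEMA))  # True
print(conforms('{"category": "sales"}', TICKET_SCHEMA))                # False
```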
Tool use
Allow Claude to interact with hundreds of external tools and APIs so it can perform a wider range of tasks.
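Tool use typically runs as a loop: the model asks for a tool, your code runs it, and the result goes back to the model. This minimal sketch replaces the model with a stub so it runs offline. The `tool_use` and `tool_result` block shapes are assumptions not stated on this page, and `get_order_status`, `fake_model`, and `run` are hypothetical.

```python
def get_order_status(order_id: str) -> str:
    """Hypothetical tool backed by a hard-coded table."""
    return {"A1": "shipped"}.get(order_id, "unknown")


TOOLS = {"get_order_status": get_order_status}


def fake_model(messages):
    """Stub model: requests the tool first, then answers from its result."""
    last = messages[-1]["content"]
    if isinstance(last, str):
        return [{"type": "tool_use", "id": "call_1",
                 "name": "get_order_status", "input": {"order_id": "A1"}}]
    return [{"type": "text", "text": f"Order A1 is {last[0]['content']}."}]


def run(prompt, model=fake_model, max_turns=5):
    messages = [{"role": "user", "content": prompt}]
    for _ in range(max_turns):
        blocks = model(messages)
        messages.append({"role": "assistant", "content": blocks})
        calls = [b for b in blocks if b["type"] == "tool_use"]
        if not calls:  # no tool requested, so this is the final answer
            return "".join(b["text"] for b in blocks if b["type"] == "text")
        # Assumption: results are returned in a user turn, matched by call id.
        results = [{"type": "tool_result", "tool_use_id": c["id"],
                    "content": TOOLS[c["name"]](**c["input"])} for c in calls]
        messages.append({"role": "user", "content": results})
    raise RuntimeError("turn limit reached")


print(run("Where is order A1?"))  # Order A1 is shipped.
```

The turn limit keeps a model that never stops calling tools from looping forever.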
Computer use
Let Claude see and operate a browser or desktop to automate work in applications that have no API.
Citations
Ground responses in source documents.
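One way to think about grounding is that each citation points at an exact span of a source document, which an application can verify. This sketch assumes a hypothetical `Citation` record with character offsets; the platform's actual citation fields may differ.

```python
from dataclasses import dataclass


@dataclass
class Citation:
    """Hypothetical citation record with a half-open character range."""
    doc_index: int
    start: int
    end: int
    cited_text: str


def is_grounded(citation: Citation, docs: list) -> bool:
    """True when the cited text appears verbatim at the stated offsets."""
    if not citation.cited_text or not 0 <= citation.doc_index < len(docs):
        return False
    span = docs[citation.doc_index][citation.start:citation.end]
    return span == citation.cited_text


docs = ["Refunds are issued within 14 days. Shipping is free."]
good = Citation(0, 0, 34, "Refunds are issued within 14 days.")
bad = Citation(0, 0, 34, "Refunds are issued within 30 days.")
print(is_grounded(good, docs), is_grounded(bad, docs))  # True False
```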
Files
Upload and reference documents across conversations.
Context window
Handle larger, more data-intensive tasks with up to 1 million tokens of context.
Compaction
Automatically summarize older context when approaching token limits.
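The idea behind compaction can be sketched client-side: once usage nears the limit, replace older messages with a summary and keep recent ones verbatim. The word-count tokenizer, the stub summarizer, the 80% trigger, and `keep_recent` are all assumptions for illustration, not the platform's settings.

```python
def count_tokens(messages):
    """Crude stand-in for a tokenizer: counts whitespace-separated words."""
    return sum(len(m.split()) for m in messages)


def summarize(messages):
    """Stub: a real system would ask a model to write this summary."""
    return f"[summary of {len(messages)} earlier messages]"


def compact(messages, limit, trigger=0.8, keep_recent=2):
    """Hypothetical compaction step; trigger and keep_recent are assumptions."""
    if count_tokens(messages) < trigger * limit or len(messages) <= keep_recent:
        return messages
    split = len(messages) - keep_recent
    return [summarize(messages[:split])] + messages[split:]


history = ["word " * 30 for _ in range(5)]
compacted = compact(history, limit=160)
print(count_tokens(history), count_tokens(compacted))  # 150 65
```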
Context editing
Automatically clear older tool calls and results from the context window.
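Unlike compaction, clearing drops content instead of summarizing it. This minimal sketch removes each stale tool call together with its result so no orphaned result remains. The flat event format and the keep-the-latest policy are hypothetical simplifications.

```python
def clear_old_tool_turns(events, keep=1):
    """Hypothetical policy: keep only the most recent `keep` tool calls."""
    call_ids = [e["id"] for e in events if e["type"] == "tool_use"]
    stale = set(call_ids[:max(len(call_ids) - keep, 0)])
    # A result's tool_use_id matches its call's id, so both halves of a stale pair are dropped.
    return [e for e in events if e.get("id", e.get("tool_use_id")) not in stale]


# Hypothetical flat transcript.
events = [
    {"type": "text", "text": "Find the failing test."},
    {"type": "tool_use", "id": "t1"},
    {"type": "tool_result", "tool_use_id": "t1"},
    {"type": "tool_use", "id": "t2"},
    {"type": "tool_result", "tool_use_id": "t2"},
]
kept = clear_old_tool_turns(events)
print([e.get("id", e.get("tool_use_id")) for e in kept])  # [None, 't2', 't2']
```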
Web search and fetch
Bring current data from the web into Claude.
Build and deploy long-running agents at scale.
Security by design
Credentials stay out of the sandbox, encryption is built in, and state persists automatically.
Observable end to end
Session tracing records what every agent did and why, with built-in analytics to improve agent performance.
Built for Claude
The underlying harness is optimized for Claude. As the model improves, your agents improve with it.
Extend and customize what Claude can do.
Model Context Protocol (MCP)
Connect Claude to your tools and data through the open standard for AI integrations.
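MCP messages use JSON-RPC 2.0. This sketch shows the server side of listing and calling one tool, leaving out initialization and transport. The `tools/list` and `tools/call` method names and result shapes are not on this page and should be checked against the MCP specification; the `add` tool and `handle` function are hypothetical.

```python
import json

# Hypothetical tool description.
ADD_TOOL = {
    "name": "add",
    "description": "Add two numbers",
    "inputSchema": {
        "type": "object",
        "properties": {"a": {"type": "number"}, "b": {"type": "number"}},
        "required": ["a", "b"],
    },
}


def handle(raw: str) -> dict:
    """Hypothetical dispatcher for one JSON-RPC request."""
    request = json.loads(raw)
    reply = {"jsonrpc": "2.0", "id": request["id"]}
    # Assumption: method names and result shapes follow the MCP specification.
    if request["method"] == "tools/list":
        reply["result"] = {"tools": [ADD_TOOL]}
    elif request["method"] == "tools/call":
        # Only one tool exists here, so the tool name is not checked.
        args = request["params"]["arguments"]
        text = str(args["a"] + args["b"])
        reply["result"] = {"content": [{"type": "text", "text": text}]}
    else:
        reply["error"] = {"code": -32601, "message": "Method not found"}
    return reply


call = json.dumps({"jsonrpc": "2.0", "id": 1, "method": "tools/call",
                   "params": {"name": "add", "arguments": {"a": 2, "b": 3}}})
print(handle(call)["result"]["content"][0]["text"])  # 5
```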
Skills
Teach Claude your expertise, procedures, and best practices through pre-built or customizable skills.
Memory stores
Agents remember across sessions by keeping memory files on your infrastructure.
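A file-backed memory can be as simple as a directory that outlives any one session. This minimal sketch uses a hypothetical `MemoryStore` class, not the platform's interface, and assumes one note per line.

```python
import tempfile
from pathlib import Path


class MemoryStore:
    """Hypothetical file-backed memory rooted at a directory you control."""

    def __init__(self, root):
        self.root = Path(root).resolve()
        self.root.mkdir(parents=True, exist_ok=True)

    def _path(self, name):
        path = (self.root / name).resolve()
        if self.root not in path.parents:  # reject names like "../secrets"
            raise ValueError("path escapes the memory directory")
        return path

    def append(self, name, note):
        path = self._path(name)
        path.parent.mkdir(parents=True, exist_ok=True)
        with path.open("a", encoding="utf-8") as f:
            f.write(note + "\n")

    def read(self, name):
        path = self._path(name)
        return path.read_text(encoding="utf-8").splitlines() if path.exists() else []


with tempfile.TemporaryDirectory() as root:
    MemoryStore(root).append("project.txt", "tests run with pytest")  # session 1
    recalled = MemoryStore(root).read("project.txt")                  # session 2
print(recalled)  # ['tests run with pytest']
```

The path check matters because file names may come from model output.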
Claude Marketplace
Use your existing Anthropic commitment to pay for Claude-powered solutions from our partners.
Controls and safeguards for your data.
Enterprise Frontier Safeguards
Eligible customers get the privacy of zero data retention (ZDR) along with state-of-the-art safeguards for detecting misuse.
Residency
On your cloud provider, choose where your data is stored and where requests are processed, with regions in Asia-Pacific, Canada, Europe, and the United States.
Your data stays yours
By default, Anthropic does not use customer data from commercial deployments to train Claude.
Batch processing
Process large volumes of requests asynchronously at 50% lower cost.
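Asynchronous results should be matched to requests by ID rather than by position. This sketch tags each request, joins simulated out-of-order results, and applies the 50% batch discount to Sonnet 5.5 prices. The `MODEL_ID` placeholder and the workload sizes are for illustration.

```python
tickets = ["Refund request", "App crashes on login"]

# Each batch entry carries a `custom_id` identifier plus request `params`.
batch = [
    {"custom_id": f"ticket-{i}",
     "params": {"model": "MODEL_ID", "max_tokens": 256,
                "messages": [{"role": "user", "content": text}]}}
    for i, text in enumerate(tickets)
]

# Simulated results in a simplified shape, arriving out of order.
results = [{"custom_id": "ticket-1", "text": "bug"},
           {"custom_id": "ticket-0", "text": "billing"}]
by_id = {r["custom_id"]: r["text"] for r in results}
labels = [by_id[entry["custom_id"]] for entry in batch]
print(labels)  # ['billing', 'bug']

# Hypothetical workload: 10,000 requests, 1,000 input and 200 output tokens each.
standard = 10_000 * (1_000 * 2.0 + 200 * 10.0) / 1_000_000
batched = standard * 0.5
print(standard, batched)  # 40.0 20.0
```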
Prompt caching
Cache background knowledge and examples to cut costs by up to about 97% and latency by about 60% for long prompts.
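The savings depend on how often a cached prefix is reused. This sketch uses the listed Fable 5.1 prices and assumes one cache write followed by cache reads that all hit before the cache expires, counting only the cached prefix. The helper `prefix_savings` is hypothetical.

```python
# Fable 5.1 prices in USD per million tokens.
INPUT, CACHE_WRITE, CACHE_READ = 10.0, 12.50, 0.25


def prefix_savings(n_requests: int) -> float:
    """Hypothetical helper: fraction saved on the prefix versus no caching."""
    # Assumption: the first request writes the cache and every later one hits it.
    cached = CACHE_WRITE + (n_requests - 1) * CACHE_READ
    uncached = n_requests * INPUT
    return 1 - cached / uncached


for n in (1, 10, 100):
    print(n, f"{prefix_savings(n):.0%}")
# 1 -25%
# 10 85%
# 100 96%
```

A single use costs more than not caching, and a second use already pays it back. The ceiling is 1 - 0.25 / 10 = 97.5%, which is in line with the figure above, although this page does not say how that figure was derived.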
Effort
Choose how hard Claude works on a task.
Advisor strategy (beta)
Faster, more affordable models call on more intelligent models to evaluate their plans or work, which improves performance.
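The control flow of this pattern can be sketched with stubs in place of both models: the fast model drafts, and the advisor only reviews. Every name here and the cap on reviews are hypothetical; this is not the beta's interface.

```python
def draft_plan(task, feedback=None):
    """Stub for the fast model: adds any advisor feedback as a first step."""
    plan = [f"run {task}"]
    if feedback:
        plan.insert(0, feedback)
    return plan


def review_plan(plan):
    """Stub for the advisor model: returns None to approve, or a missing step."""
    return None if "back up data" in plan else "back up data"


def plan_with_advisor(task, max_reviews=2):
    plan = draft_plan(task)
    for _ in range(max_reviews):  # assumption: cap calls to the pricier model
        feedback = review_plan(plan)
        if feedback is None:
            break
        plan = draft_plan(task, feedback)
    return plan


print(plan_with_advisor("migration"))  # ['back up data', 'run migration']
```

Keeping the advisor to short reviews means most tokens are generated at the cheaper model's rate.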
Your command center, with analytics and controls built in.
Build your request
Classify all customer support tickets into the most relevant category.
Here is the list of categories to choose from: {{CATEGORY_LIST}}
Here is the content of the support ticket: {{TICKET_CONTENT}}
You are an AI assistant specialized in classifying customer support tickets. Your task is to analyze the content of a given ticket and assign it to the most appropriate category from a predefined list. You will also provide reasoning for your classification decision.
First, let's review the available categories:
<category_list>
{{CATEGORY_LIST}}
</category_list>
Now, here is the content of the support ticket you need to classify:
<ticket_content>
{{TICKET_CONTENT}}
</ticket_content>
Please follow these steps to complete the task:
– Carefully read and analyze the ticket content.
– Consider how the content relates to each of the available categories.
– Choose the most appropriate category for the ticket.
– Provide a detailed explanation of your reasoning process.
Use the following structure for your response:
<classification_analysis>
In this section, break down your thought process:
– Quote the most relevant parts of the ticket content.
– List each category and note how it relates to the ticket content.
– For each category, provide arguments for and against classifying the ticket into that category.
– Rank the top 3 most likely categories.
</classification_analysis>
<classification>
<category>Your chosen category goes here</category>
<reasoning>A concise summary of your reasoning for choosing this category</reasoning>
</classification>
Remember to be thorough in your analysis and clear in your explanation. Your goal is to provide an accurate classification with well-supported reasoning.
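Using a prompt like this from code takes two steps: fill the {{...}} variables, then extract the tagged answer. This minimal sketch uses a shortened copy of the template and a hand-written sample reply. The categories, the ticket text, and the `fill` and `parse` helpers are hypothetical.

```python
import re

# Shortened copy of the prompt template.
TEMPLATE = (
    "<category_list>\n{{CATEGORY_LIST}}\n</category_list>\n"
    "<ticket_content>\n{{TICKET_CONTENT}}\n</ticket_content>"
)
CATEGORIES = ["Billing", "Technical", "Account"]  # hypothetical categories


def fill(template, **values):
    """Replace each {{NAME}} in one pass; a missing value raises KeyError."""
    return re.sub(r"\{\{(\w+)\}\}", lambda m: values[m.group(1)], template)


def parse(reply, categories):
    """Return (category, reasoning) from the classification block."""
    match = re.search(
        r"<classification>\s*<category>(.*?)</category>\s*"
        r"<reasoning>(.*?)</reasoning>\s*</classification>",
        reply, re.DOTALL)
    if match is None:
        raise ValueError("no classification block found")
    category, reasoning = (group.strip() for group in match.groups())
    if category not in categories:
        raise ValueError(f"unexpected category: {category}")
    return category, reasoning


prompt = fill(TEMPLATE, CATEGORY_LIST="\n".join(CATEGORIES),
              TICKET_CONTENT="I was charged twice.")
# Hand-written sample reply, not model output.
reply = ("<classification_analysis>Mentions a charge.</classification_analysis>\n"
         "<classification>\n<category>Billing</category>\n"
         "<reasoning>Duplicate charge.</reasoning>\n</classification>")
print(parse(reply, CATEGORIES))  # ('Billing', 'Duplicate charge.')
```

Checking the category against the list catches replies that invent a label.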
Build
Prototype prompts, upload skills and files, and configure your agents.
Deploy
Run agents on hosted environments with vaults and memory.
Monitor
Track usage, cost, caching, and rate limits by model and by API key.
Manage
Control API keys, members, token limits, and security per workspace.
“Developers want agents that can take on real software work and finish it. In our testing across GitHub Copilot CLI and VS Code, Claude Opus 5.5 used among the fewest tokens and steps we measured. In VS Code, it solved more terminal tasks than Opus 5 in less than half the steps. More than making individual tasks more efficient, it’s making developers’ bigger projects more achievable.”
“For Lovable builders, Opus 5.5 means faster builds with the same quality, whether you’re starting from scratch or working on a live app. It gathers context once, makes fewer and more complete edits, and doesn’t get stuck retrying, finishing in a third to half fewer steps and using significantly fewer tokens along the way.”
“With Claude Opus 5.5, we’ve seen a clear improvement in token efficiency across our internal evaluations, as we’ve been able to complete the same tasks both cheaper and faster.”
“Financial firms need outputs that are consistently correct. At its lowest effort setting, Claude Opus 5.5 beat Opus 5 at high effort on our BigFinance Bench with about 60% fewer output tokens. Its answers are shorter and better structured, and its slides come out denser, more in line with industry standards.”
“Claude Opus 5.5 is the first model we’d default to at medium effort. In our testing it matched Opus 5 on high effort, while using 20 to 25% fewer output tokens. On long, messy investigations it always came back with a clear, actionable answer. This means our customers get more done for less.”
“Our customers use Box AI on enormous amounts of content, so speed and cost are a top priority. In our evaluations, Claude Opus 5.5 used a third of the tokens Opus 5 did, and its answers were 40% less verbose without losing accuracy. We expect that to matter a lot for teams running agents across their content in areas like financial services and the public sector.”

“In Epic’s early testing, Claude Sonnet 5.5 cleared the same quality bar you’d expect from a higher-tier model, holding up on a system design audit and a data-flow review. The new model managed tens of thousands of lines of code for gameplay system architecture, kept responses snappy, handled multi-hour tasks, and delivered with less prescriptive prompting.”
“Without changing any of our prompts, Claude Sonnet 5.5 did better than Sonnet 5 on almost all of our offline Slackbot evals, in fewer steps and with about 14% fewer output tokens. When someone gives Slackbot a task, quality and speed are what matter most, and Sonnet 5.5 allows Slackbot to deliver better outcomes for users, faster.”
“We fed Claude Sonnet 5.5 hundreds of real support use cases across replies and escalation requests. It made fewer wrong decisions and resolved tickets faster than the Claude models we use in production today. Tickets were processed 20% faster, getting our customers the help they need without the wait.”
“Claude Fable 5.1 is a leading model for our incident investigation evals, which use real production incidents to assess how effectively our agent, Bits Investigation, can produce root cause analyses. We evaluate our agent's output against root causes identified by our engineers. In these evaluations, it has demonstrated stronger reasoning than Opus 5 and has successfully diagnosed the most complex production incidents we've tested.”
“We're moving our Opus 5 traffic in Devin to Claude Fable 5.1 on launch day. It matched or edged out Fable 5 in our testing at a lower cost per task, and with the new cache read pricing a Fable-class model is finally economical for the workloads we'd kept on Opus, starting with code review.”
“We asked Claude Fable 5.1 to review a clinical research project for Rakuten Medical that three other frontier models had signed off on. It found a gap none of them had seen and insisted on testing it further. It then proposed a completely new hypothesis, turning a dataset we had written off into a new research direction in one afternoon. It's the first time a frontier model like Claude has empowered us to explore new research in this way.”
“The standout in Claude Fable 5.1 is the writing: more understandable, more meaningful, and it follows our writing guidance better. In blind tests against Fable 5, I preferred its writing and output. And in Canva Code it built a rhythm game with real music and on-beat gameplay matched to the level it generated, something no other model we tested delivered.”
“On our research suite, Claude Fable 5.1 set new best scores. On one task it came up with a novel solution along a completely different axis than we'd seen from other models or from human researchers in the past, which took its results well above the previous plateau. It's better at creative problem solving and getting that flash of insight you need to solve a difficult problem.”
“The decision to choose Claude was entirely data-driven. We tested multiple model providers side by side, and Claude consistently delivered the best results for case resolution rates and customer satisfaction scores.”
“The partnership with Anthropic has been exceptional—their guidance and support have helped our engineering teams maximize the models.”